# Claude Plugins

Anthropic's own plugins for Claude, and the `claude-plugins-official` marketplace for Claude Code.

> **Submitting a plugin?** Submit it at **[claude.ai/directory/manage](https://claude.ai/directory/manage)**. Plugins accepted there are served across Claude products. Pull requests to this repository are not monitored.

## What is changing

- **All plugins are now submitted at [claude.ai/directory/manage](https://claude.ai/directory/manage)** and are served from there across Claude products.
- **`.claude-plugin/marketplace.json` is being phased out for third-party plugins.** It will be reduced over time to Anthropic's own plugins.
- **This repository is the home of Anthropic's own plugins.** Its checks cover the plugin folders here, not the plugins hosted in other repositories.

> **⚠️ Important:** Make sure you trust a plugin before installing, updating, or using it. Anthropic does not control what MCP servers, files, or other software are included in plugins and cannot verify that they will work as intended or that they won't change. See each plugin's homepage for more information.

## Structure

- **`/plugins`** - Internal plugins developed and maintained by Anthropic
- **`/external_plugins`** - Third-party plugins added before submissions moved to [claude.ai/directory/manage](https://claude.ai/directory/manage), plus Anthropic's channel plugins (Discord, fakechat, iMessage and Telegram)

## Installation

Install plugins directly from this marketplace through Claude Code's plugin system. Run `/plugin install {plugin-name}@claude-plugins-official`, or browse for the plugin in `/plugin > Discover`.

## Contributing

### Third-party plugins

Submit and manage your plugin at [claude.ai/directory/manage](https://claude.ai/directory/manage). Do not open a pull request here: pull requests are not monitored, and `marketplace.json` is being reduced to Anthropic's own plugins.

### Anthropic plugins

Plugins in `/plugins` are developed by Anthropic team members. See `/plugins/example-plugin` for a reference implementation. Every folder in `/plugins` is checked on each pull request, whether or not `marketplace.json` lists it.

## Plugin structure

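Each plugin follows a standard structure ([skill-bundle plugins](#skill-bundle-plugins), which ship without a `plugin.json`, are the exception):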

```
plugin-name/
├── .claude-plugin/
│   └── plugin.json      # Plugin metadata (required)
├── .mcp.json            # MCP server configuration (optional)
├── commands/            # Slash commands (optional)
├── agents/              # Agent definitions (optional)
├── skills/              # Skill definitions (optional)
└── README.md            # Documentation
```
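As a rough local sanity check, this layout can be verified with a short script. This is a minimal sketch, not the check this repository runs: `check_plugin` is a hypothetical helper, it only tests that files exist and parse as JSON, and the one-field manifest in the demo is an assumption rather than the full `plugin.json` schema.

```python
import json
import tempfile
from pathlib import Path

OPTIONAL_DIRS = ("commands", "agents", "skills")


def check_plugin(root: Path) -> list[str]:
    """Return layout problems found in a plugin folder (hypothetical helper)."""
    problems = []
    manifest = root / ".claude-plugin" / "plugin.json"
    if not manifest.is_file():
        problems.append("missing .claude-plugin/plugin.json")

    # Any JSON file that is present must at least parse; fields are not validated.
    for path in (manifest, root / ".mcp.json"):
        if path.is_file():
            try:
                json.loads(path.read_text(encoding="utf-8"))
            except json.JSONDecodeError:
                problems.append(f"invalid JSON: {path.name}")

    # Optional folders may be absent, but must be directories when present.
    for name in OPTIONAL_DIRS:
        path = root / name
        if path.exists() and not path.is_dir():
            problems.append(f"not a directory: {name}")
    return problems


with tempfile.TemporaryDirectory() as tmp:
    plugin = Path(tmp) / "plugin-name"
    plugin.mkdir()
    before = check_plugin(plugin)

    # Assumption: a manifest with only a `name` field, for illustration.
    (plugin / ".claude-plugin").mkdir()
    (plugin / ".claude-plugin" / "plugin.json").write_text(
        '{"name": "plugin-name"}', encoding="utf-8"
    )
    after = check_plugin(plugin)

print(before)  # ['missing .claude-plugin/plugin.json']
print(after)  # []
```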

## Plugin names are immutable

The `name` field in a marketplace entry is an **immutable slug**. Once a plugin has been published, its `name` must not change: users have it installed under that slug, and renaming it breaks their install with a `plugin-not-found` error.

- To change how a plugin is labeled in the UI, set or update `displayName` instead.
- If a rename is genuinely unavoidable, add an entry to the top-level `renames` map in `.claude-plugin/marketplace.json` so existing installs auto-migrate:

```json
{
  "renames": {
    "old-name": "new-name"
  }
}
```

The Claude Code plugin loader reads this map and transparently rewrites the old slug to the new one on the user's next sync.
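The effect of the `renames` map can be modeled in a few lines, which also gives a way to spot a rename that would break existing installs. This is a minimal sketch, not the loader's actual code: `resolve_slug` and `broken_installs` are hypothetical helpers. Entries live in `plugins`, and the `renames` map rewrites an old slug to the new one.

```python
def resolve_slug(installed: str, marketplace: dict) -> str:
    """Map an installed slug to a current entry name (hypothetical helper)."""
    # Entries are listed in "plugins".
    names = {plugin["name"] for plugin in marketplace["plugins"]}
    # The renames map rewrites the old slug to the new one.
    renames = marketplace.get("renames", {})
    slug = renames.get(installed, installed)
    if slug not in names:
        raise LookupError(f"plugin-not-found: {installed}")
    return slug


def broken_installs(published: dict, proposed: dict) -> list[str]:
    """List published slugs that no longer resolve (hypothetical helper)."""
    broken = []
    for plugin in published["plugins"]:
        try:
            resolve_slug(plugin["name"], proposed)
        except LookupError:
            broken.append(plugin["name"])
    return broken


published = {"plugins": [{"name": "old-name"}]}
without_map = {"plugins": [{"name": "new-name"}]}
with_map = {**without_map, "renames": {"old-name": "new-name"}}

print(broken_installs(published, without_map))  # ['old-name']
print(broken_installs(published, with_map))  # []
print(resolve_slug("old-name", with_map))  # new-name
```

In this model only `name` takes part in the lookup, so editing `displayName` leaves existing installs untouched.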

## Skill-bundle plugins

When a plugin's source repository ships skills (`SKILL.md` files) without a `.claude-plugin/plugin.json` manifest, the marketplace entry can declare the skills directly using `strict: false` and an explicit `skills` array.

```json
{
  "name": "example-bundle",
  "description": "Brief description of the bundled skills.",
  "author": { "name": "Author Name" },
  "category": "development",
  "source": {
    "source": "git-subdir",
    "url": "https://github.com/example-org/sdk.git",
    "path": "packages/agent-skills",
    "ref": "main",
    "sha": "<commit sha>"
  },
  "strict": false,
  "skills": [
    "./skill-a",
    "./skill-b",
    "./skill-c"
  ],
  "homepage": "https://github.com/example-org/sdk"
}
```

Each path in `skills` is relative to `source.path` and points to a directory containing a `SKILL.md`. Paths can be more than one level deep. For example, `["./libA/skill-1", "./libB/skill-2"]` exposes a curated subset of skills across multiple library subdirectories. Each skill is registered as `<plugin-name>:<skill-name>` in Claude Code.
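The path rules can be sketched as follows, showing where each `SKILL.md` is expected inside the source repository. This is an illustration, not Claude Code's implementation: `resolve_skills` is a hypothetical helper.

```python
from pathlib import PurePosixPath


def resolve_skills(entry: dict) -> list[str]:
    """List the expected SKILL.md paths (hypothetical helper)."""
    base = PurePosixPath(entry["source"]["path"])
    resolved = []
    for relative in entry["skills"]:
        # Joining drops the leading "./", giving a path from the repository root.
        skill_dir = base / relative
        resolved.append(str(skill_dir / "SKILL.md"))
    return resolved


# Only the fields the helper reads are included here.
entry = {
    "source": {"path": "packages/agent-skills"},
    "skills": ["./libA/skill-1", "./libB/skill-2"],
}

skills = resolve_skills(entry)
for path in skills:
    print(path)
# packages/agent-skills/libA/skill-1/SKILL.md
# packages/agent-skills/libB/skill-2/SKILL.md
```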

For the underlying schema, see [Strict mode](https://code.claude.com/docs/en/plugin-marketplaces) in the marketplace documentation.

## License

See each plugin for its LICENSE file.

## Documentation

For more information on developing Claude Code plugins, see the [official documentation](https://code.claude.com/docs/en/plugins).
